---
name: single-agent-loop
description: Move a multi-agent system (router, planner, subagents) toward one agent loop with skills and tools, one measured change at a time. Use when asked to audit subagents, decide which to fold, merge, keep or call as tools, fold a subagent into a skill, or check whether a fold held up.
---

# Single agent loop

This skill takes a codebase where a router or orchestrator delegates to specialist
subagents and moves it, in stages, toward one agent loop that loads skills and tools on
demand. Every change is measured against the same eval before and after, and a subagent
only goes away when the numbers say the replacement holds.

Keeping a subagent is a fine outcome. The goal is a system you have evidence for, not the
smallest possible number of agents.

## The steps

Read only the file for the step you are on.

| Step | File | Done when |
| --- | --- | --- |
| 0. Audit | `steps/00-audit.md` | The person has seen the inventory and agreed to the verdicts |
| 1. Baseline | `steps/01-baseline.md` | The current system has a score the person trusts |
| 2. Merge | `steps/02-merge.md` | One pair is merged and compared |
| 3. Fold | `steps/03-fold.md` | One subagent is folded and compared |
| 4. Keep as a tool | `steps/04-as-tool.md` | One kept subagent is called as a tool and compared |
| 5. Upkeep | `steps/05-upkeep.md` | The prompt, skills and ownership rules are tidy |

Steps 2 to 4 repeat, once per row of the plan.

## How to run it

Start at step 0, unless `single-loop/PLAN.md` already exists in the repo. If it does, read
it and pick up at the first unticked box in its status list, then the first unticked item
in its worklist.
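
The worklist part of the resume rule can be sketched as a small lookup. This is a minimal
sketch for a plan with a `## Worklist` heading and `- [ ]` checkboxes, as in the kit's
example run. Both functions are hypothetical.

```python
import re
from typing import Optional


def first_unticked(plan: str, heading: str) -> Optional[str]:
    """Return the first `- [ ]` item under the given `##` heading, or None."""
    inside = False
    for line in plan.splitlines():
        if line.startswith("## "):
            # Track whether the lines that follow belong to the wanted section.
            inside = line[3:].strip().lower() == heading.lower()
            continue
        match = re.match(r"\s*- \[ \] (.+)", line)
        if inside and match:
            return match.group(1).strip()
    return None


def resume_point(plan: str) -> Optional[str]:
    # The worklist sits under a heading named "Worklist".
    return first_unticked(plan, "Worklist")
```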

For each change in the plan:

1. Make the one change on its own branch or commit. If the folder is not a git
   repository, run `git init` and commit the starting state first, with the person's
   okay. Commit `single-loop/` along with the code, so the plan travels with it. If the
   repo ignores that folder, say so at the first check-in. Keep eval results and traces
   out of git unless the team wants them shared.
2. Run the eval as the next variant. Variants are numbered in the order changes are made,
   not by their place in the worklist: the first change made is `v1`.
3. Run `scripts/compare.py` against the last variant that was kept.
4. Check in (see "Check-ins") with the comparison and your recommendation: keep, fix or
   revert, or rerun if the result is unclear (see "When a result is unclear"). The person
   makes that call.
5. Tick the item in `single-loop/PLAN.md` and fill in its section under "Changes" with
   the numbers and the decision.
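
Items 2 and 3 can be sketched as two lookups over the changes made so far. The `history`
list and the function names are hypothetical, and the sketch assumes every change that
reached an eval run took a number, whether or not it was kept.

```python
from typing import List, Tuple

# Hypothetical record: (variant, decision) pairs in the order the changes were made.
History = List[Tuple[str, str]]


def next_variant(history: History) -> str:
    # Assumption: reverted changes still used up a number.
    return f"v{len(history) + 1}"


def last_kept(history: History) -> str:
    """Walk back to the newest kept variant, or the baseline if none was kept."""
    for variant, decision in reversed(history):
        if decision == "keep":
            return variant
    return "baseline"


def compare_command(flow_dir: str, history: History) -> List[str]:
    # Argument order from this skill: <flow dir> <before> <after>.
    return ["python3", "scripts/compare.py", flow_dir,
            last_kept(history), next_variant(history)]
```

With `v1` kept and `v2` reverted, the next change is `v3` and it is compared against `v1`,
since `v1` is the system still in place.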

## Check-ins

The person decides and you recommend. They know things the code does not: who owns an
agent, which failures hurt, what is about to change. Stop at the same four points every
time:

1. **After the audit**, before anything is built on the verdicts.
2. **Before a paid run no earlier check-in covered**, with its size: how many
   conversations, an estimate of the tokens, and what that estimate is based on. In
   practice this is the baseline. After that, stops 3 and 4 name the next change together
   with every eval run it needs and their estimates. A merge or an as-tool change needs
   one run, the new variant. A fold that produces a skill needs two: the new variant, and
   a check with and without the skill on that domain's tasks. You can say that without
   opening the next step's file. A yes at stop 3 or 4 covers building that change and
   those runs, once each. It does not cover a rerun, or keeping the change. Anything a
   result leads to afterwards (more reps, a run without a skill that turned out not to be
   needed) is a new spend and needs its own yes. Do not stop a second time between
   building a change and running the evals the person already agreed to. Do write one
   line before the run starts, without waiting for an answer: what you exercised with no
   model (unit tests, an offline run) and what the paid run will be the first to exercise.
3. **After the baseline**, before the first change.
4. **After each change**, once it is compared, before the next one starts. A change is one
   row of the worklist: one subagent folded, one pair merged, one subagent turned into a
   tool. That is one check-in per change, not one per edit inside it.
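
The runs one yes covers can be sketched as a list of names and sizes in conversations. The
function and its parameters are hypothetical. The size of the skill check is passed in.

```python
from typing import List, Tuple


def runs_to_approve(kind: str, tasks: int, reps: int, skill_check_size: int = 0,
                    produces_skill: bool = False) -> List[Tuple[str, int]]:
    """List the paid runs a change needs, each with its number of conversations."""
    if kind not in {"merge", "fold", "as-tool"}:
        raise ValueError(f"unknown change: {kind}")
    # Every change needs the new variant: tasks times reps.
    runs = [("new variant", tasks * reps)]
    if kind == "fold" and produces_skill:
        # The with and without skill check on that domain's tasks.
        runs.append(("skill check", skill_check_size))
    return runs
```

A run that is not on this list, such as a rerun, goes back to the person as a new spend.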

When step 1 has to build an eval, it can add questions before the first paid run: what it
needs in order to build one, and a sign-off on the tasks it wrote. Those are stops too. End
your turn and wait for the answer. They do not use the check-in layout, since they ask for
material, not a decision.

At each of the four stops, end your turn with a check-in in this layout. The question is
the last line: nothing comes before the heading or after the question. Keep it to about
fifteen lines with at most one small table. The check-in after a change has more to carry
and may run to about twenty-five. The detail lives in `single-loop/PLAN.md`.

```text
## Check-in: <which stop, for example "after the baseline">

**Found**
- <first, a direct answer to anything the person asked since the last check-in>
- <two to four lines: the numbers or verdicts, and anything that surprised you>
- <anything you did that the plan did not ask for: a file you edited, where the code is>

**Recommend**
- <one next action, and the reason in a sentence. If it leads to a paid run, its size and token estimate>
- <the other choice worth knowing about, if there is one, and what it costs>

**Need from you**
- <one question with its answers spelled out, for example "Fold returns next? yes / merge orders and shipping first">
```

One question means one decision, answerable in a word or two. After a change it is
"Keep it and go on to <next item>? keep and go on / keep and stop / fix / revert". When
you are recommending more reps or another paid run first, ask that instead, with its size:
"Rerun t01 and t10 first, 16 conversations? rerun / keep / revert". A second open choice
goes under Recommend as the other option. Questions only an owner can answer do not fit
here. Say how many there are and that they are in `PLAN.md` under "Open questions for
owners", and ask only the one that blocks the next step, if any.
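
The layout rules are mechanical enough to sketch as a check on a draft. The function is
hypothetical. It assumes only non-blank lines count, and it treats "about fifteen" and
"about twenty-five" as hard limits, which is stricter than the rule.

```python
from typing import List

LABELS = ["**Found**", "**Recommend**", "**Need from you**"]


def checkin_problems(text: str, after_change: bool = False) -> List[str]:
    """Return what is wrong with a draft check-in. An empty list means it fits."""
    # Assumption: blank lines do not count toward the length.
    lines = [line.strip() for line in text.splitlines() if line.strip()]
    problems = []
    if not lines or not lines[0].startswith("## Check-in:"):
        problems.append("heading is not first")
    if [line for line in lines if line in LABELS] != LABELS:
        problems.append("sections missing or out of order")
    else:
        # Exactly one line, holding one question, may follow the last label.
        asks = lines[lines.index(LABELS[-1]) + 1:]
        if len(asks) != 1 or asks[0].count("?") != 1:
            problems.append("does not end on one question")
    if len(lines) > (25 if after_change else 15):
        problems.append("too long")
    return problems
```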

Rules for check-ins:

- A stop means stop. Do not start the next piece of work in the same turn, not even
  reading for it.
- One answer covers one stop. A yes to the spend is not a yes to the verdicts.
- A request that lists several steps at once does not remove the stops between them. Only
  the person saying so in plain words does. If they do, still write each check-in to
  `PLAN.md` as you go.
- With a long worklist, the person can ask you to keep going while results are clean.
  Clean means the change holds, no task is worse in any rep, and no route changed on a
  task the change should not touch. Write that check-in to `PLAN.md` and move on. In this
  mode that counts as the person's keep. Stop and check in as usual the moment a task gets
  worse, a route moves on a task the change should not touch, a check is skipped, or a run
  errors. Never offer this before the first change has had a full check-in.
- If the person's answer to a check-in also asks you something, answer it in a line
  before you carry on. Do not hold it for the next check-in.
- If the run surprised you (a task got worse, a number moved the wrong way, a check was
  skipped), say it under Found. Do not leave it for a summary at the end.
- If nobody is there to answer, stop at the check-in and leave it as the last thing you
  wrote.
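
The keep-going rule can be sketched as one predicate. The `Outcome` record and its fields
are hypothetical stand-ins for what you read out of the comparison and the traces.

```python
from dataclasses import dataclass, field
from typing import Set


@dataclass
class Outcome:
    # Hypothetical summary of one compared change.
    holds: bool
    worse_tasks: Set[str] = field(default_factory=set)    # worse in any rep
    moved_routes: Set[str] = field(default_factory=set)   # route changed
    touched_tasks: Set[str] = field(default_factory=set)  # meant to be affected
    skipped_checks: int = 0
    errors: int = 0


def may_move_on(outcome: Outcome, asked_to_keep_going: bool,
                first_change_checked_in: bool) -> bool:
    """True only when the check-in can go to PLAN.md without ending the turn."""
    if not (asked_to_keep_going and first_change_checked_in):
        return False
    # A moved route only matters here on tasks the change should not touch.
    stray_routes = outcome.moved_routes - outcome.touched_tasks
    return (outcome.holds
            and not outcome.worse_tasks
            and not stray_routes
            and outcome.skipped_checks == 0
            and outcome.errors == 0)
```

Stopping is the default: any single failed condition leads to a normal check-in.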

## When a result is unclear

`compare.py` can say a change scores worse and, in the same output, that the task changed
in a single rep and may be noise. If that task is off the changed path and its trace shows
no cause, you cannot stand behind keep, fix or revert. Recommend more reps instead, at the
check-in, as a paid run with its size and estimate:

1. Pick the tasks: each one whose score changed in a single rep, and each one the change
   should not touch whose route changed. Four more reps of each is a reasonable start.
   `estimate.py <flow dir> <variant> --only <ids> --reps 4` gives the size of each side.
2. Run them on both sides, the last kept variant and the new one, under new variant names
   that pair up: `baseline-rerun-v1` and `v1-rerun`. Do not add more reps of a task to a
   variant that has already been compared. Filling in a task that only has a harness
   error is different, and goes in the variant it belongs to.
3. The old side has to run on the old code. Check out the commit the last kept variant was
   scored on in a second working copy (`git worktree add`), run the eval there, and point
   its output at the same results folder. Record the commit each rerun used. Remove the
   second copy afterwards.
4. Compare the two rerun variants, then report each task over all of its reps on each
   side, the first run included. Check in again with keep, fix or revert. More reps make a
   small effect less likely, not impossible, so say how many reps the answer rests on.
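
The bookkeeping in these steps can be sketched as follows. The functions are hypothetical.
They assume pass or fail scores (1 or 0) per rep, and read "changed in a single rep" as pass
counts that differ by one, which may not be how `compare.py` decides it.

```python
from typing import Dict, List, Set, Tuple

# Assumption: each task maps to a list of 1 (pass) or 0 (fail), one per rep.
Scores = Dict[str, List[int]]


def pick_tasks(before: Scores, after: Scores, stray_routes: Set[str]) -> List[str]:
    """Tasks one rep apart, plus off-path tasks whose route changed."""
    one_rep = {task for task in before.keys() & after.keys()
               if abs(sum(before[task]) - sum(after[task])) == 1}
    return sorted(one_rep | stray_routes)


def rerun_names(kept: str, new: str) -> Tuple[str, str]:
    # Paired names, so neither compared variant gets extra reps.
    return f"{kept}-rerun-{new}", f"{new}-rerun"


def rerun_size(tasks: List[str], reps: int = 4) -> int:
    # Both sides run, so the count doubles.
    return len(tasks) * reps * 2


def pooled(first: Scores, rerun: Scores, task: str) -> Tuple[int, int]:
    """Passes and total reps for one side, the first run included."""
    reps = first[task] + rerun[task]
    return sum(reps), len(reps)
```

Two tasks at four reps on two sides is where the 16 conversations in the example rerun
question come from.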

## What holds in every step

- **One change per eval run.** If two things change at once, nobody can say which one
  moved the score.
- **No change without a task on its chains.** Before a merge, fold or tool conversion,
  the eval must have a task for every production chain that includes the agents being
  changed, and that task must grade the end of the chain. `scripts/chain_coverage.py`
  checks that the task exists. You check what it grades by reading it. If you ran the
  script for these agents at the baseline and neither the eval nor the traces have
  changed, cite that run. Step 1 also lists the other breaks to expect (a lost rule, a
  shortcut, a wrong pick, an unwanted write) and which tasks would notice each. There is
  no way round a chain with no task: the change waits until it has one. A gap in the break
  map is the person's call: recommend adding the task first, and if they go ahead without
  it, write the gap in `change.md` and say at the check-in that the result says nothing
  about that break.
- **Score the system you would keep, and keep the old code until the person says keep.**
  In the variant you run, no model is offered the old path: take it out of every prompt,
  tool list and list of targets that names it, for the main agent and every other subagent.
  The old code and prompt files stay in the repo, unused, so a revert is one step. Once
  the person says keep, delete them. Deleting then must change nothing a model sees. If
  it would, it is a change of its own, with its own variant.
- **Any edit to the main agent's prompt or tool list reaches every task.** Each sentence
  and each tool definition is paid for on every call, and it can change how unrelated
  tasks are routed. Keep such edits as small as the change allows, and say in `change.md`
  exactly what you edited there.
- **Read routes, not only scores.** After every change, look at "Paths that changed" in
  the `compare.py` output. Pass `--exclude` for the main agent and for the agent the
  change removes, whose route is meant to move, so what is left is what you did not
  intend. Open the traces of those tasks. A task can keep passing while it goes through
  an extra agent. Report a route that moved with what it costs in model calls and tokens,
  and whether the unchanged system does the same from rep to rep. If the section is
  missing because the rows do not record which agents ran, say that routes were not
  checked.
- **Eval runs spend money.** Before a paid run, say how big it is (tasks times reps) and
  give a token estimate from `scripts/estimate.py`, which works from a run that was already
  measured. Say what the estimate rests on and how far to trust it. After the run, show the
  estimate next to what was used. Do not turn tokens into money unless the person gives you
  their prices. Say that the estimate leaves out your own usage while reading and editing,
  which this skill cannot measure.
- **Use what the team already has.** Their evals, their runner, their idioms. Do not bring
  in a framework.
- **Every verdict cites evidence**: a file and line, or a number from the traces. Say when
  something is inferred.
- **Leave alone what the team does not own.** An agent run by another company or behind
  another team's endpoint gets flagged, not edited.
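
The chain and route rules can be sketched together, to show what each one looks at. This
is an illustration, not the logic of `chain_coverage.py` or `compare.py`. The functions are
hypothetical, and they count a task for a chain when it runs that whole set of agents.

```python
from typing import Dict, Iterable, List, Set, Tuple

# Hypothetical shape: task id to the agents it ran through, in order.
Routes = Dict[str, List[str]]


def uncovered_chains(chains: Iterable[Set[str]], tasks: Routes,
                     changing: Set[str]) -> List[Set[str]]:
    """Production chains that include a changing agent and have no eval task."""
    # A task counts for a chain when it ran that whole set of agents.
    ran = [set(route) for route in tasks.values()]
    return [chain for chain in chains
            if chain & changing and not any(chain <= agents for agents in ran)]


def moved_routes(before: Routes, after: Routes,
                 exclude: Set[str]) -> Dict[str, Tuple[List[str], List[str]]]:
    """Tasks whose route differs once the excluded agents are dropped."""
    moved = {}
    for task in sorted(before.keys() & after.keys()):
        old = [agent for agent in before[task] if agent not in exclude]
        new = [agent for agent in after[task] if agent not in exclude]
        if old != new:
            moved[task] = (old, new)
    return moved
```

Excluding the main agent and the removed one hides the move you planned, so a task that
picked up an extra agent stands out even if it still passes.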

## Scripts and templates

Everything here sits in this skill's folder, next to this file. The scripts are plain
Python 3 with no dependencies. Run them with `--help` for the details.

- `scripts/coupling_map.py traces.jsonl` shows which subagents carry the traffic and which
  ones always run together.
- `scripts/compare.py <flow dir> <before> <after>` puts two eval runs side by side on task
  completion, latency, model calls, tokens and cost, lists the tasks whose writes or
  routes changed, and says whether the change holds. The flow dir is the folder with one
  subfolder per variant, `.claude/hillclimb/<name>/` unless the team keeps results
  somewhere else.
- `scripts/chain_coverage.py <traces> <flow dir> baseline` lists every set of agents that
  run together in production and the eval tasks that cover it, and fails when a chain has
  none.
- `scripts/estimate.py <flow dir> <measured variant> --reps N` estimates the tokens the
  next run will use from one already measured, and with `--actual <variant>` shows the
  estimate next to what a finished run used.
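
One simple way to estimate from a measured run is each task's mean tokens times the reps.
This sketch shows that arithmetic so you can explain what such an estimate rests on. It is
an assumption, not what `scripts/estimate.py` is known to do, and the row fields `task` and
`tokens` are hypothetical.

```python
from collections import defaultdict
from statistics import mean
from typing import Dict, Iterable, List, Optional


def estimate_tokens(rows: Iterable[dict], reps: int,
                    only: Optional[List[str]] = None) -> int:
    """Sum each task's mean measured tokens, times the planned reps."""
    by_task: Dict[str, List[int]] = defaultdict(list)
    for row in rows:
        # Assumption: one row per conversation, with "task" and "tokens" fields.
        if only is None or row["task"] in only:
            by_task[row["task"]].append(row["tokens"])
    return round(sum(mean(used) for used in by_task.values()) * reps)


def miss(estimate: int, actual: int) -> float:
    """How far the run landed from the estimate, as a fraction of the estimate."""
    return (actual - estimate) / estimate
```

An estimate like this assumes the next variant behaves like the measured one, so trust it
less when the change alters routes or the main agent's prompt.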

| Template | Used in |
| --- | --- |
| `templates/inventory.tsv`, `templates/PLAN.md` | Step 0 |
| `templates/skill-template.md`, `templates/skill_loader.py` | Step 3 |
| `templates/tool_spec.md` | Steps 3 and 4 |
| `templates/subagent_response.schema.json` | Step 4 |
| `templates/CONTRIBUTING-skills.md` | Step 5 |

## Commands this leans on

The steps hand off to these where they do the job better than anything written here:

- `/claude-api build-eval` builds or adapts an eval set.
- `/claude-api hillclimb` tunes a prompt, skill or tool description against an eval.
- `/claude-api prompt-audit` finds instructions written for older models.
- `/claude-api cost-optimize` profiles spend once the design has settled.
- `/skill-creator` writes and audits skills. It is a plugin:
  `/plugin install skill-creator@claude-plugins-official`.
- `/skill-doctor` shows what each skill costs and how often it is used.

If one of them is not available in the session, say so and do that part by hand from the
step file.
